# Overview
Source: https://modelcontextprotocol.io/specification/2026-07-28/basic/index

The Model Context Protocol consists of several key components that work together:

* **Base Protocol**: Core JSON-RPC message types
* **Versioning and Compatibility**: Protocol version negotiation, extension negotiation, and interoperability with earlier protocol revisions
* **Message Patterns**: Messaging patterns supported by the core protocol, including request and response, multi round-trip requests (MRTR), and subscribe and notify
* **Authorization**: Authentication and authorization framework for HTTP-based transports
* **Server Features**: Resources, prompts, and tools exposed by servers
* **Client Features**: Elicitation provided by clients; sampling and root directory lists are [deprecated](/specification/2026-07-28/deprecated)
* **Utilities**: Cross-cutting concerns like argument completion and pagination; logging is [deprecated](/specification/2026-07-28/deprecated)

All implementations **MUST** support the base protocol, versioning,
and the message patterns. Other components **MAY** be implemented based on the specific needs of the
application.

These protocol layers separate concerns cleanly while enabling rich interactions between
clients and servers. The modular design lets each implementation support exactly the
features it needs.

## Messages

All messages between MCP clients and servers **MUST** follow the
[JSON-RPC 2.0](https://www.jsonrpc.org/specification) specification. The protocol defines
these types of messages:

### Requests

[Requests](/specification/2026-07-28/schema#jsonrpcrequest) are sent from the client to the server to initiate an operation.

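```typescript
// Simplified shape; the linked schema is the authoritative definition.
interface JSONRPCRequest {
  jsonrpc: "2.0";
  id: string | number; // string or integer, never null
  method: string;
  params?: {
    [key: string]: unknown;
  };
}
```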

* Requests **MUST** include a string or integer ID.
* Unlike base JSON-RPC, the ID **MUST NOT** be `null`.
* The request ID **MUST NOT** match the ID of any other request the sender has issued and
  not yet received a response for.
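
The ID rules above amount to tracking which requests are still outstanding. A minimal, non-normative sketch of that bookkeeping follows; the `InFlightIds` class and its method names are hypothetical and are not part of any MCP SDK.

```typescript
type RequestId = string | number;

// Hypothetical helper: tracks the IDs of requests still awaiting a response.
class InFlightIds {
  private pending = new Set<RequestId>();
  private counter = 0;

  // Returns an integer ID that no outstanding request is using.
  allocate(): RequestId {
    do {
      this.counter += 1;
    } while (this.pending.has(this.counter));
    this.pending.add(this.counter);
    return this.counter;
  }

  // Records a caller-chosen ID, rejecting null, non-integers, and duplicates.
  register(id: unknown): void {
    if (typeof id !== "string" && !Number.isInteger(id)) {
      throw new Error("Request ID must be a string or integer");
    }
    if (this.pending.has(id as RequestId)) {
      throw new Error("Request ID is already in flight");
    }
    this.pending.add(id as RequestId);
  }

  // Releases an ID once its response arrives; false means it was not pending.
  settle(id: RequestId): boolean {
    return this.pending.delete(id);
  }
}
```

Only outstanding IDs need to be remembered, so the set shrinks as responses arrive instead of growing for the life of the process.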

### Responses

Responses are sent in reply to requests and contain either the result or the error of the operation.

#### Result Responses

[Result responses](/specification/2026-07-28/schema#jsonrpcresultresponse) are sent when the operation completes successfully.

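```typescript
// Simplified shape; the linked schema is the authoritative definition.
interface JSONRPCResultResponse {
  jsonrpc: "2.0";
  id: string | number; // echoes the request ID
  result: {
    resultType: string;
    [key: string]: unknown;
  };
}
```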

* Result responses **MUST** include the same ID as the request they correspond to.
* Result responses **MUST** include a `result` field.
* The `result` **MAY** follow any JSON object structure.
* The `result` **MUST** include a `resultType` field to indicate the type of the result.

##### ResultType

MCP supports polymorphic result types, allowing servers to return different structures based on the outcome of the request.
The `resultType` field is a string that identifies the type of result being returned, and clients
can use it to determine how to parse and handle the `result` object.

* A `resultType` of `"complete"` indicates the request completed successfully and the result contains the final content.
* A `resultType` of `"input_required"` indicates the request is incomplete and more information is needed to process it. The result contains an [`InputRequiredResult`](/specification/2026-07-28/basic/patterns/mrtr#inputrequiredresult) object describing the additional information needed.
* Extensions **MAY** add `ResultType` values. The set of supported `ResultType` values **MUST** consist of the values defined in the core protocol plus any additional values from supported extensions that are advertised via capabilities.
* A `resultType` value the client does not recognize **MUST** be considered invalid.
* For backward compatibility with servers implementing earlier protocol versions, which do not include `resultType`, clients **MUST** treat an absent `resultType` as `"complete"`.
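
On the client side, these rules can be sketched as a single lookup. This non-normative example assumes the core set is exactly the two values listed above; the `resolveResultType` function and its `extensionTypes` parameter are hypothetical names.

```typescript
// Assumption: the core set is the two values listed in this section.
const CORE_RESULT_TYPES = ["complete", "input_required"];

// Hypothetical helper: returns the effective result type or throws if invalid.
// extensionTypes holds values contributed by extensions advertised via capabilities.
function resolveResultType(
  result: Record<string, unknown>,
  extensionTypes: string[] = [],
): string {
  const value = result["resultType"];
  // Servers on earlier protocol versions omit the field entirely.
  if (value === undefined) {
    return "complete";
  }
  const supported = [...CORE_RESULT_TYPES, ...extensionTypes];
  if (typeof value === "string" && supported.includes(value)) {
    return value;
  }
  throw new Error(`Invalid resultType: ${String(value)}`);
}
```

An absent field and an unrecognized value are handled differently: only the former falls back to `"complete"`.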

#### Error Responses

[Error responses](/specification/2026-07-28/schema#jsonrpcerrorresponse) are sent when the operation fails or encounters an error.

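```typescript
// Simplified shape; the linked schema is the authoritative definition.
interface JSONRPCErrorResponse {
  jsonrpc: "2.0";
  id?: string | number; // absent only if the request ID could not be read
  error: {
    code: number; // integer
    message: string;
    data?: unknown;
  };
}
```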

* Error responses **MUST** include the same ID as the request they correspond to (except in error cases where the ID could not be read due to a malformed request).
* Error responses **MUST** include an `error` field with a `code` and `message`.
* Error codes **MUST** be integers.
* The `error` object **MAY** include a `data` member with additional information of any type, such
  as nested errors.
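
One way to apply these rules is to build every error response through one function that echoes the request ID whenever it is readable. The sketch below is non-normative; `buildErrorResponse` and `RpcErrorResponse` are hypothetical names, and it assumes an unreadable ID is simply omitted, as the optional `id` in the shape above allows.

```typescript
type RequestId = string | number;

interface RpcErrorResponse {
  jsonrpc: "2.0";
  id?: RequestId;
  error: { code: number; message: string; data?: unknown };
}

// Hypothetical helper: request is the parsed payload, or undefined if parsing failed.
function buildErrorResponse(
  request: unknown,
  code: number,
  message: string,
  data?: unknown,
): RpcErrorResponse {
  if (!Number.isInteger(code)) {
    throw new Error("Error codes must be integers");
  }
  const response: RpcErrorResponse = { jsonrpc: "2.0", error: { code, message } };
  if (data !== undefined) {
    response.error.data = data;
  }
  // Echo the ID when one can be read; assumption: otherwise leave it out.
  if (typeof request === "object" && request !== null) {
    const id = (request as { id?: unknown }).id;
    if (typeof id === "string" || Number.isInteger(id)) {
      response.id = id as RequestId;
    }
  }
  return response;
}
```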

#### Error Codes

MCP uses the standard JSON-RPC 2.0 error codes (`-32700`, `-32600` to `-32603`)
for general protocol failures.

JSON-RPC 2.0 reserves the range `-32000` to `-32099` for implementation-defined
server errors. MCP partitions this range as follows:

* **`-32000` to `-32019` — legacy.** Codes in this sub-range were allocated by
  implementations before this policy was introduced. New codes **MUST NOT** be
  allocated in this sub-range, and new implementations **SHOULD NOT** use codes
  from this sub-range at all. Apart from `-32002` (see below), receivers
  **MUST NOT** assume any specific meaning for these codes.
* **`-32020` to `-32099` — reserved for the MCP specification.** Error codes
  in this sub-range are defined exclusively by the MCP specification and
  recorded in the [schema](/specification/2026-07-28/schema). Implementations
  **MUST NOT** emit any code from this sub-range that is not defined by this
  specification and **MUST** use defined codes only with their specified
  meanings.

MCP defines the following error codes:

| Code | Name |
| - | - |
| `-32020` | [`HeaderMismatch`](/specification/2026-07-28/schema#headermismatcherror) |
| `-32021` | [`MissingRequiredClientCapability`](/specification/2026-07-28/schema#missingrequiredclientcapabilityerror) |
| `-32022` | [`UnsupportedProtocolVersion`](/specification/2026-07-28/schema#unsupportedprotocolversionerror) |

Codes defined by earlier protocol versions remain reserved and will not be
reused. Implementations of this protocol version **MUST NOT** emit these codes:

* `-32002` — resource not found (2025-11-25 and earlier; replaced by `-32602`).
  Clients [**SHOULD** still
  accept `-32002`](/specification/2026-07-28/server/resources#error-handling) from
  servers implementing earlier versions.
* `-32042` — URL elicitation required (2025-11-25 only).

Errors that are purely local to an implementation (for example, a request
timeout raised inside an SDK) are not currently assigned codes by this
specification. Implementations surfacing local errors in JSON-RPC-shaped
structures should ensure they cannot be mistaken for errors received from the
peer. Future versions of the specification may define standard codes for
common local error conditions in the reserved sub-range.

New error codes for purposes not defined by this specification **SHOULD** be
allocated outside the JSON-RPC reserved range (`-32768` to `-32000`); the
remainder of the integer space is available for application-defined errors.
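
The ranges above overlap, so the order of the checks matters when classifying a code. A non-normative sketch follows; the function names and category labels are hypothetical, and only the numeric ranges come from this section.

```typescript
// Hypothetical labels for the ranges described in this section.
type CodeClass =
  | "retired"
  | "jsonrpc-standard"
  | "legacy"
  | "mcp-defined"
  | "mcp-reserved"
  | "jsonrpc-reserved"
  | "application";

function classifyErrorCode(code: number): CodeClass {
  // Retired codes sit inside wider ranges, so they are checked first.
  if (code === -32002 || code === -32042) return "retired";
  if (code === -32700 || (code >= -32603 && code <= -32600)) return "jsonrpc-standard";
  if (code >= -32019 && code <= -32000) return "legacy";
  if (code >= -32022 && code <= -32020) return "mcp-defined";
  if (code >= -32099 && code <= -32020) return "mcp-reserved";
  if (code >= -32768 && code <= -32000) return "jsonrpc-reserved";
  return "application";
}

// True for codes a new implementation can emit without breaking a MUST or SHOULD above.
function isSafeToEmit(code: number): boolean {
  const kind = classifyErrorCode(code);
  return kind === "jsonrpc-standard" || kind === "mcp-defined" || kind === "application";
}
```

This check covers only what an implementation emits; a client may still receive `-32002` from a server on an earlier version.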

### Notifications

[Notifications](/specification/2026-07-28/schema#jsonrpcnotification) are one-way messages sent from the client to the server or vice versa.
The receiver **MUST NOT** send a response.

```typescript
// Simplified shape; the linked schema is the authoritative definition.
interface JSONRPCNotification {
  jsonrpc: "2.0";
  method: string;
  params?: {
    [key: string]: unknown;
  };
}
```

* Notifications **MUST NOT** include an ID.
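
The message types above can be told apart by which fields are present. This non-normative sketch inspects only the envelope, not `params` or `result`; `classifyMessage` and its labels are hypothetical names.

```typescript
// Hypothetical labels for the message types described above.
type MessageKind = "request" | "notification" | "result" | "error" | "invalid";

function classifyMessage(msg: Record<string, unknown>): MessageKind {
  if (msg["jsonrpc"] !== "2.0") return "invalid";
  const id = msg["id"];
  const hasValidId = typeof id === "string" || Number.isInteger(id);

  if (typeof msg["method"] === "string") {
    // No ID at all means a notification; a null or malformed ID is not allowed.
    if (!("id" in msg)) return "notification";
    return hasValidId ? "request" : "invalid";
  }
  // JSON-RPC 2.0 forbids a response carrying both members.
  if ("result" in msg && "error" in msg) return "invalid";
  if ("result" in msg) return hasValidId ? "result" : "invalid";
  // An error response may lack an ID if the request was malformed.
  if ("error" in msg) return "error";
  return "invalid";
}
```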

### Message Patterns

MCP supports several [Message Patterns](/specification/2026-07-28/basic/patterns) that define how clients and servers interact:

1. **[Request and Response](/specification/2026-07-28/basic/patterns#request-and-response)**: A client sends a request to the server, and the server responds with a result or error.
2. **[Multi Round-Trip Requests (MRTR)](/specification/2026-07-28/basic/patterns#multi-round-trip-requests)**: A server requires additional client input (e.g., elicitation) to complete a request.
3. **[Subscribe and Notify](/specification/2026-07-28/basic/patterns#subscribe-and-notify)**: A client subscribes to a stream of notifications from the server, which are sent as they occur.

## Statelessness

The Model Context Protocol (MCP) is a **stateless protocol**: all the
information needed to process a request is contained in the request itself.
A server processes each request independently; no state should be inferred
from previous requests, even those on the same connection or stream.

Specifically:

* Servers **MUST NOT** rely on prior requests over the same connection to
  establish context (e.g., capabilities, protocol version, client identity).
  Every request supplies this metadata in its [`_meta`](#_meta) field.
* Servers **SHOULD** be prepared to handle requests associated with multiple
  tasks, threads, or conversations.
* Servers **SHOULD NOT** require that a client reuse the same connection or process to
  perform related operations.
* Clients **SHOULD NOT** use an individual task, thread, or conversation as the
  lifetime boundary for the STDIO process.
* State that needs to span multiple requests (e.g., long-running tasks,
  application-level handles) **MUST** be referenced by an explicit identifier
  the client passes on each request.

> [!NOTE]
>
> This implies that an open connection, such as a STDIO process, is not a
> conversation or session: clients may interleave unrelated requests on the same
> transport, and a server must not treat connection or process identity as a
> proxy for conversation or session continuity.
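
To illustrate explicit identifiers, the non-normative sketch below keys multi-request state by a handle the client passes back on each call, so the handler never looks at the connection. The tools `create_cart` and `add_item`, the `cartId` argument, and the in-memory `Map` are all hypothetical.

```typescript
// Hypothetical store: state is keyed by handle, never by connection.
const carts = new Map<string, string[]>();
let nextCart = 0;

// Hypothetical handler: it receives no connection object at all.
function handleTool(
  toolName: string,
  args: Record<string, string>,
): Record<string, unknown> {
  if (toolName === "create_cart") {
    nextCart += 1;
    const cartId = `cart-${nextCart}`;
    carts.set(cartId, []);
    return { cartId }; // the client passes this handle on later requests
  }
  if (toolName === "add_item") {
    const items = carts.get(args["cartId"]);
    if (items === undefined) {
      throw new Error("Unknown cartId");
    }
    items.push(args["item"]);
    return { itemCount: items.length };
  }
  throw new Error(`Unknown tool: ${toolName}`);
}
```

Requests for different carts can be interleaved on one transport without interfering. A real deployment would likely use unguessable handles and a store shared across server instances instead of a counter and a local `Map`.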

Long-lived requests like
[`subscriptions/listen`](/specification/2026-07-28/basic/patterns/subscriptions)
remain request/response exchanges; the response is an open stream of notifications.
Their state is scoped to the request itself, not to the connection underneath.

> [!NOTE]
>
> For a walkthrough of how the per-request model maps to SDK code, see the
> [Architecture guide](/docs/2026-07-28/learn/architecture#example).

## Auth

MCP provides an [Authorization](/specification/2026-07-28/basic/authorization) framework for use with HTTP.
Implementations using an HTTP-based transport **SHOULD** conform to that framework,
whereas implementations using the STDIO transport **SHOULD NOT** follow it
and instead retrieve credentials from the environment.

Additionally, clients and servers **MAY** negotiate their own custom authentication and
authorization strategies.

For further discussions and contributions to the evolution of MCP's auth mechanisms, join
us in
[GitHub Discussions](https://github.com/modelcontextprotocol/specification/discussions)
to help shape the future of the protocol!

## Schema

The full specification of the protocol is defined as a
[TypeScript schema](https://github.com/modelcontextprotocol/specification/blob/main/schema/2026-07-28/schema.ts).
This is the source of truth for all protocol messages and structures.

A
[JSON Schema](https://github.com/modelcontextprotocol/specification/blob/main/schema/2026-07-28/schema.json)
is automatically generated from the TypeScript source of truth for use with
automated tooling.

## JSON Schema Usage

The Model Context Protocol uses JSON Schema for validation throughout the protocol. This section clarifies how JSON Schema should be used within MCP messages.

### Schema Dialect

MCP supports JSON Schema with the following rules:

1. **Default dialect**: When a schema does not include a `$schema` field, it defaults to [JSON Schema 2020-12](https://json-schema.org/draft/2020-12/schema).
2. **Explicit dialect**: Schemas **MAY** include a `$schema` field to specify a different dialect.
3. **Supported dialects**: Implementations **MUST** support at least 2020-12 and **SHOULD** document which additional dialects they support.
4. **Recommendation**: It is **RECOMMENDED** that implementors use JSON Schema 2020-12.

### Example Usage

#### Default dialect (2020-12)

```json
{
  "type": "object",
  "properties": {
    "name": { "type": "string" },
    "age": { "type": "integer", "minimum": 0 }
  },
  "required": ["name"]
}
```

#### Explicit dialect (draft-07)

```json
{
  "$schema": "http://json-schema.org/draft-07/schema#",
  "type": "object",
  "properties": {
    "name": { "type": "string" },
    "age": { "type": "integer", "minimum": 0 }
  },
  "required": ["name"]
}
```

### Implementation Requirements

* Clients and servers **MUST** support JSON Schema 2020-12 for schemas without an explicit `$schema` field.
* Clients and servers **MUST** validate schemas according to their declared or default dialect. They **MUST** handle unsupported dialects gracefully by returning an appropriate error indicating the dialect is not supported.
* Clients and servers **SHOULD** document which schema dialects they support.
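
Dialect selection can happen before any validator runs. The non-normative sketch below assumes an implementation that also supports draft-07 and that ignores an empty trailing `#` when comparing URIs; `resolveDialect` is a hypothetical name.

```typescript
const DEFAULT_DIALECT = "https://json-schema.org/draft/2020-12/schema";

// Assumption: this implementation supports draft-07 in addition to the default.
const SUPPORTED_DIALECTS = new Set([
  DEFAULT_DIALECT,
  "http://json-schema.org/draft-07/schema",
]);

// Hypothetical helper: returns the dialect URI to validate with, or throws.
function resolveDialect(schema: Record<string, unknown>): string {
  const declared = schema["$schema"];
  if (declared === undefined) {
    return DEFAULT_DIALECT;
  }
  if (typeof declared !== "string") {
    throw new Error("$schema must be a string");
  }
  // Assumption: an empty trailing fragment does not change the dialect.
  const normalized = declared.replace(/#$/, "");
  if (!SUPPORTED_DIALECTS.has(normalized)) {
    throw new Error(`Unsupported JSON Schema dialect: ${declared}`);
  }
  return normalized;
}
```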

### Schema Validation

* Schemas **MUST** be valid according to their declared or default dialect.

### `$ref` Resolution

JSON Schema 2020-12 permits `$ref` to point at an absolute URI. Implementations **MUST NOT**
automatically dereference `$ref` values that resolve to a network URI, including a relative `$ref`
such as `address.json` under an `https:` `$id`.

Implementations **MAY** offer an opt-in mode that fetches non-local `$ref`s, but that mode
**MUST** be disabled by default. It **SHOULD** enforce an allowlist of hosts (or, at
minimum, reject loopback, link-local, and private network addresses), apply timeouts and
size limits, and log dereferenced URIs.

Schemas that fail to validate due to an unresolved external `$ref` **SHOULD** be rejected
rather than silently treated as permissive.
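
Because a relative `$ref` can resolve to a network URI, the check has to run on the resolved URI instead of the literal string. This non-normative, deny-by-default sketch uses the standard `URL` class; `isLocalRef`, `baseId` (the enclosing `$id`), and `localIds` (the schemas already held in memory) are hypothetical names.

```typescript
// Hypothetical helper: true only if ref can be satisfied without fetching anything.
function isLocalRef(
  ref: string,
  baseId: string | undefined,
  localIds: Set<string>,
): boolean {
  // Fragment-only references point into the current schema resource.
  if (ref.startsWith("#")) {
    return true;
  }
  let resolved: URL;
  try {
    resolved = new URL(ref, baseId);
  } catch {
    return false; // e.g., a relative reference with no base to resolve against
  }
  // Assumption: localIds holds absolute URIs without fragments.
  resolved.hash = "";
  return localIds.has(resolved.href);
}
```

A caller would reject the schema whenever this returns `false`. For example, `address.json` under the `$id` `https://example.com/schemas/person.json` resolves to `https://example.com/schemas/address.json`, which is accepted only if that schema is already loaded.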

### Composition-Keyword Resource Use

Composition keywords (`anyOf`, `oneOf`, `allOf`, `if`/`then`/`else`) and `$defs` enable
expressive schemas but can be expensive to validate. Implementations **SHOULD** apply
reasonable bounds, such as a maximum schema depth, a cap on the total number of subschemas,
or a per-validation time budget, to prevent a malicious schema from acting as a denial-of-service
vector against the validator.
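
Depth and size bounds can be checked cheaply before compiling a schema. The non-normative sketch below counts every JSON value, a coarse upper bound on the number of subschemas; `checkSchemaBounds` is a hypothetical name and the default limits are arbitrary assumptions.

```typescript
// Hypothetical helper; the default limits are illustrative assumptions.
function checkSchemaBounds(schema: unknown, maxDepth = 32, maxNodes = 10000): void {
  // An explicit stack keeps deep input from overflowing the call stack.
  const stack: Array<[unknown, number]> = [[schema, 1]];
  let nodes = 0;
  while (stack.length > 0) {
    const [node, depth] = stack.pop()!;
    nodes += 1;
    if (nodes > maxNodes) {
      throw new Error("Schema exceeds maximum size");
    }
    if (typeof node !== "object" || node === null) {
      continue;
    }
    if (depth > maxDepth) {
      throw new Error("Schema exceeds maximum depth");
    }
    // Object.values covers both object members and array elements.
    for (const child of Object.values(node)) {
      stack.push([child, depth + 1]);
    }
  }
}
```

This pass does not follow `$ref`, so a small schema whose `$defs` reference one another many times can still be expensive; a per-validation time budget covers that case.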

## General Fields

### `_meta`

The `_meta` property/parameter lets clients and servers attach additional metadata
to their interactions.

Certain key names are reserved by MCP for protocol-level metadata, as specified below;
implementations **MUST NOT** make assumptions about values at these keys.

**Key name format:** valid `_meta` key names have two segments: an optional **prefix** and a **name**.

**Prefix:**

* If specified, **MUST** be a series of labels separated by dots (`.`), followed by a slash (`/`).
  * Labels **MUST** start with a letter and end with a letter or digit; interior characters can be letters, digits, or hyphens (`-`).
  * Implementations **SHOULD** use reverse DNS notation (e.g., `com.example/` rather than `example.com/`).
* Any prefix where the second label is `modelcontextprotocol` or `mcp` is **reserved** for MCP use.
  * For example: `io.modelcontextprotocol/`, `dev.mcp/`, `org.modelcontextprotocol.api/`, and `com.mcp.tools/` are all reserved.
  * However, `com.example.mcp/` is NOT reserved, as the second label is `example`.

**Name:**

* Unless empty, **MUST** begin and end with an alphanumeric character (`[a-z0-9A-Z]`).
* **MAY** contain hyphens (`-`), underscores (`_`), dots (`.`), and alphanumerics in between.
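
The prefix and name rules above translate into one regular expression. This non-normative sketch assumes "letter" means an ASCII letter and compares reserved labels case-sensitively; the function names are hypothetical.

```typescript
// Assumption: letters are ASCII only.
const LABEL = "[A-Za-z](?:[A-Za-z0-9-]*[A-Za-z0-9])?";
const KEY_NAME = "(?:[A-Za-z0-9](?:[A-Za-z0-9._-]*[A-Za-z0-9])?)?"; // may be empty

// Group 1 captures the prefix without its trailing slash.
const META_KEY = new RegExp(`^(?:(${LABEL}(?:\\.${LABEL})*)/)?${KEY_NAME}$`);

// Hypothetical helper: checks the key name format.
function isValidMetaKey(key: string): boolean {
  return META_KEY.test(key);
}

// Hypothetical helper: checks whether the second prefix label is reserved.
// Assumption: the comparison is case-sensitive.
function hasReservedPrefix(key: string): boolean {
  const prefix = META_KEY.exec(key)?.[1];
  if (prefix === undefined) {
    return false;
  }
  const second = prefix.split(".")[1];
  return second === "modelcontextprotocol" || second === "mcp";
}
```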

**Reserved keys:**

The following `_meta` keys are reserved by this specification:

| Key | Description | Defined in |
| - | - | - |
| `progressToken` | Opts the request into progress notifications | [Progress](/specification/2026-07-28/basic/patterns/progress) |
| `io.modelcontextprotocol/protocolVersion` | Protocol version for a request | Per-request protocol fields (below) |
| `io.modelcontextprotocol/clientInfo` | Client name and version | Per-request protocol fields (below) |
| `io.modelcontextprotocol/clientCapabilities` | Client capabilities relevant to a request | Per-request protocol fields (below) |
| `io.modelcontextprotocol/logLevel` | Minimum log level the server should emit for a request | [Logging](/specification/2026-07-28/server/utilities/logging) |
| `io.modelcontextprotocol/serverInfo` | Server name and version | Per-response protocol fields (below) |
| `io.modelcontextprotocol/subscriptionId` | Correlates a notification with its originating subscription | [Subscriptions](/specification/2026-07-28/basic/patterns/subscriptions) |
| `traceparent`, `tracestate`, `baggage` | OpenTelemetry trace context propagation | OpenTelemetry trace context (below) |

Official [extensions](/specification/2026-07-28/basic/versioning#extension-negotiation)
define additional `_meta` keys under the `io.modelcontextprotocol/` prefix, and
third-party extensions use their own vendor prefix.
In both cases the keys are specified in the extension's documentation.

**Per-request protocol fields:**

Client requests carry the following `io.modelcontextprotocol/*` fields in `_meta`;
fields marked as required **MUST** be included on every request. Servers use these
to identify the protocol version and capabilities in use without relying on any
prior connection state. See
[Versioning and Compatibility][lifecycle] for version negotiation rules.

| Key | Type | Required | Description |
| - | - | - | - |
| `io.modelcontextprotocol/protocolVersion` | `string` | Yes | Protocol version for this request (e.g., `"2026-07-28"`) |
| `io.modelcontextprotocol/clientInfo` | `Implementation` | No | Client name and version |
| `io.modelcontextprotocol/clientCapabilities` | `ClientCapabilities` | Yes | Client capabilities relevant to this request |
| `io.modelcontextprotocol/logLevel` | `LoggingLevel` | No | Minimum log level the server should emit for this request |

A request missing any required field is malformed; the server **MUST** reject it with
JSON-RPC error code `-32602` (Invalid params). On HTTP, the response status **MUST** be
`400 Bad Request`.

Clients **SHOULD** include `io.modelcontextprotocol/clientInfo` on every request
unless specifically configured not to do so.

A server **MUST NOT** rely on capabilities the client has not declared. If
processing a request requires a capability the client did not include in
`io.modelcontextprotocol/clientCapabilities`, the server **MUST** return a
[`MissingRequiredClientCapabilityError`](/specification/2026-07-28/schema#missingrequiredclientcapabilityerror)
(`-32021`) whose `data.requiredCapabilities` lists the missing capabilities. On
HTTP, the response status **MUST** be `400 Bad Request`.
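
A server might run both checks at the start of every request. The sketch below is non-normative: `checkRequestMeta` and the message strings are hypothetical, it compares only top-level capability names, and it assumes `data.requiredCapabilities` is an object keyed by capability name (the schema is authoritative for the exact shape).

```typescript
interface RpcError {
  code: number;
  message: string;
  data?: { requiredCapabilities: Record<string, object> };
}

// Hypothetical helper: returns the error to send, or null if the request may proceed.
// On HTTP, either error is sent with status 400.
function checkRequestMeta(
  meta: Record<string, unknown> | undefined,
  needed: string[],
): RpcError | null {
  const version = meta?.["io.modelcontextprotocol/protocolVersion"];
  const caps = meta?.["io.modelcontextprotocol/clientCapabilities"];
  if (typeof version !== "string" || typeof caps !== "object" || caps === null) {
    return { code: -32602, message: "Invalid params" };
  }
  const declared = new Set(Object.keys(caps));
  const missing = needed.filter((capability) => !declared.has(capability));
  if (missing.length === 0) {
    return null;
  }
  // Assumption: missing capabilities are reported as an object keyed by name.
  const requiredCapabilities: Record<string, object> = {};
  for (const capability of missing) {
    requiredCapabilities[capability] = {};
  }
  return {
    code: -32021,
    message: "Missing required client capability",
    data: { requiredCapabilities },
  };
}
```

An empty `clientCapabilities` object passes the required-field check; it only fails once the request needs a capability.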

**Per-response protocol fields:**

Servers **SHOULD** include the following `io.modelcontextprotocol/*` field in
every result's `_meta`, unless specifically configured not to do so, to
identify themselves without relying on any prior connection state:

| Key | Type | Required | Description |
| - | - | - | - |
| `io.modelcontextprotocol/serverInfo` | `Implementation` | No | Server name and version |

> [!NOTE]
>
> `io.modelcontextprotocol/clientInfo` and `io.modelcontextprotocol/serverInfo`
> are self-reported by the sender and are not verified by the protocol. They are
> intended for display, logging, and debugging. Implementations **SHOULD NOT**
> use them to change the behavior of the client or server, and **SHOULD NOT**
> rely on them for security decisions.
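
A server can attach this field in one place on the way out. In this non-normative sketch, `withServerInfo` is a hypothetical name, `Implementation` is reduced to `name` and `version`, and passing `undefined` stands in for being configured not to send the field.

```typescript
// Assumption: reduced to the two fields described in the table above.
interface Implementation {
  name: string;
  version: string;
}

interface RpcResult {
  _meta?: Record<string, unknown>;
  [key: string]: unknown;
}

// Hypothetical helper: adds serverInfo without mutating the input or
// dropping any _meta keys already present.
function withServerInfo(result: RpcResult, serverInfo?: Implementation): RpcResult {
  if (serverInfo === undefined) {
    return result;
  }
  return {
    ...result,
    _meta: { ...result._meta, "io.modelcontextprotocol/serverInfo": serverInfo },
  };
}
```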

On notifications delivered via a [`subscriptions/listen`][subscriptions-listen] stream,
the server **MUST** include `io.modelcontextprotocol/subscriptionId` in `_meta` so the
client can correlate the notification with the originating subscription request.
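
On the client, that correlation can be a map lookup. In this non-normative sketch, `_meta` sits inside the notification's `params` and the identifier is the JSON-RPC ID (a string or number) of the `subscriptions/listen` request; `SubscriptionRouter` and its methods are hypothetical names.

```typescript
// _meta is carried inside params.
interface RpcNotification {
  jsonrpc: "2.0";
  method: string;
  params?: { _meta?: Record<string, unknown>; [key: string]: unknown };
}

type Listener = (notification: RpcNotification) => void;

// Hypothetical helper: routes each notification to the subscription that requested it.
class SubscriptionRouter {
  private listeners = new Map<unknown, Listener>();

  // The identifier is the JSON-RPC ID of the subscriptions/listen request.
  add(subscriptionId: string | number, listener: Listener): void {
    this.listeners.set(subscriptionId, listener);
  }

  // Returns false if the notification matches no known subscription.
  dispatch(notification: RpcNotification): boolean {
    const id = notification.params?._meta?.["io.modelcontextprotocol/subscriptionId"];
    const listener = this.listeners.get(id);
    if (listener === undefined) {
      return false;
    }
    listener(notification);
    return true;
  }
}
```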

[lifecycle]: /specification/2026-07-28/basic/versioning

[subscriptions-listen]: /specification/2026-07-28/basic/patterns/subscriptions

**OpenTelemetry trace context:**

As an exception to the prefix requirement above, the keys `traceparent`, `tracestate`, and
`baggage` are reserved for [OpenTelemetry](https://opentelemetry.io/) trace context propagation.
When present, `traceparent` and `tracestate` values **MUST** follow the [W3C Trace Context](https://www.w3.org/TR/trace-context/)
format, and `baggage` values **MUST** follow the [W3C Baggage](https://www.w3.org/TR/baggage/) format.

This exception exists to maintain compatibility with existing implementations and
[OpenTelemetry semantic conventions for MCP](https://opentelemetry.io/docs/specs/semconv/gen-ai/mcp/).

Non-normative example of trace context in `_meta`:

```json
{
  "jsonrpc": "2.0",
  "id": 2,
  "method": "tools/call",
  "params": {
    "name": "get_weather",
    "arguments": {
      "location": "New York"
    },
    "_meta": {
      "io.modelcontextprotocol/protocolVersion": "2026-07-28",
      "io.modelcontextprotocol/clientInfo": {
        "name": "ExampleClient",
        "version": "1.0.0"
      },
      "io.modelcontextprotocol/clientCapabilities": {},
      "traceparent": "00-0af7651916cd43dd8448eb211c80319c-00f067aa0ba902b7-01"
    }
  }
}
```
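
The `traceparent` value above has four hyphen-separated fields: version, trace ID, parent ID, and flags. As a non-normative sketch, the hypothetical `parseTraceparent` function below handles only version `00` of the W3C format; an OpenTelemetry propagator would normally do this work.

```typescript
interface TraceParent {
  traceId: string;
  parentId: string;
  sampled: boolean;
}

// Assumption: only version 00 is handled (lowercase hex, fixed field widths).
const TRACEPARENT_V00 = /^00-([0-9a-f]{32})-([0-9a-f]{16})-([0-9a-f]{2})$/;

// Hypothetical helper: returns null for absent or malformed values.
function parseTraceparent(value: unknown): TraceParent | null {
  if (typeof value !== "string") {
    return null;
  }
  const match = TRACEPARENT_V00.exec(value);
  if (match === null) {
    return null;
  }
  const [, traceId, parentId, flags] = match;
  // W3C Trace Context treats all-zero IDs as invalid.
  if (/^0+$/.test(traceId) || /^0+$/.test(parentId)) {
    return null;
  }
  // The least significant flag bit is the sampled flag.
  return { traceId, parentId, sampled: (parseInt(flags, 16) & 1) === 1 };
}
```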

### `icons`

The `icons` property provides a standardized way for servers to expose visual identifiers for their resources, tools, prompts, and implementations. Icons enhance user interfaces by providing visual context and improving the discoverability of available functionality.

Icons are represented as an array of `Icon` objects, where each icon includes:

* `src`: A URI pointing to the icon resource (required). This can be:
  * An HTTP/HTTPS URL pointing to an image file (the security considerations below limit consumers to HTTPS)
  * A data URI with base64-encoded image data
* `mimeType`: Optional MIME type override, for when the type reported for `src` is missing or generic
* `sizes`: Optional array of size specifications (e.g., `["48x48"]`, `["any"]` for scalable formats like SVG, or `["48x48", "96x96"]` for multiple sizes)
* `theme`: Optional theme preference (`light` or `dark`) for the icon background

**Required MIME type support:**

Clients that support rendering icons **MUST** support at least the following MIME types:

* `image/png` - PNG images (safe, universal compatibility)
* `image/jpeg` (and `image/jpg`) - JPEG images (safe, universal compatibility)

Clients that support rendering icons **SHOULD** also support:

* `image/svg+xml` - SVG images (scalable, but require the security precautions noted below)
* `image/webp` - WebP images (modern, efficient format)

**Security considerations:**

Consumers of icon metadata **MUST** take appropriate security precautions when handling icons to prevent compromise:

* Treat icon metadata and icon bytes as untrusted inputs and defend against network, privacy, and parsing risks.
* Ensure that the icon URI is either a HTTPS or `data:` URI. Clients **MUST** reject icon URIs that use unsafe schemes and redirects, such as `javascript:`, `file:`, `ftp:`, `ws:`, or local app URI schemes.
  * Disallow scheme changes and redirects to hosts on different origins.
* Be resilient against resource exhaustion attacks stemming from oversized images, large dimensions, or excessive frames (e.g., in GIFs).
  * Consumers **MAY** set limits for image and content size.
* Fetch icons without credentials. Do not send cookies, `Authorization` headers, or client credentials.
* Verify that icon URIs are from the same origin as the server. This minimizes the risk of exposing data or tracking information to third parties.
* Exercise caution when fetching and rendering icons, as the payload **MAY** contain executable content (e.g., SVG with [embedded JavaScript](https://www.w3.org/TR/SVG11/script.html) or [extended capabilities](https://www.w3.org/TR/SVG11/extend.html)).
  * Consumers **MAY** choose to disallow specific file types or otherwise sanitize icon files before rendering.
* Validate MIME types and file contents before rendering. Treat the MIME type information as advisory. Detect content type via magic bytes; reject on mismatch or unknown types.
  * Maintain a strict allowlist of image types.
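
The URI and content checks above can be sketched as two gates, one before fetching and one before rendering. This example is non-normative and partial: the function names and the 1 MB limit are assumptions, the allowlist holds only PNG and JPEG, and it does not check image dimensions or frame counts.

```typescript
// Hypothetical gate before fetching: data: URIs, or HTTPS on the server's own origin.
function isAllowedIconUri(src: string, serverOrigin: string): boolean {
  let url: URL;
  try {
    url = new URL(src);
  } catch {
    return false;
  }
  if (url.protocol === "data:") {
    return true;
  }
  return url.protocol === "https:" && url.origin === serverOrigin;
}

// Detects the type from magic bytes; assumption: only PNG and JPEG are allowlisted.
function sniffImageType(bytes: Uint8Array): string | null {
  const startsWith = (signature: number[]) =>
    signature.every((byte, i) => bytes[i] === byte);
  if (startsWith([0x89, 0x50, 0x4e, 0x47, 0x0d, 0x0a, 0x1a, 0x0a])) return "image/png";
  if (startsWith([0xff, 0xd8, 0xff])) return "image/jpeg";
  return null;
}

// Hypothetical gate before rendering; the size limit is an arbitrary assumption.
function isAcceptableIcon(
  bytes: Uint8Array,
  declaredType?: string,
  maxBytes = 1000000,
): boolean {
  if (bytes.length > maxBytes) {
    return false;
  }
  const actual = sniffImageType(bytes);
  if (actual === null) {
    return false;
  }
  // The declared type is advisory, but a mismatch is rejected.
  const declared = declaredType === "image/jpg" ? "image/jpeg" : declaredType;
  return declared === undefined || declared === actual;
}
```

With the Fetch API, the options `credentials: "omit"` and `redirect: "error"` are one simple way to cover the credential and redirect points, at the cost of refusing same-origin redirects too.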

**Usage:**

Icons can be attached to:

* `Implementation`: Visual identifier for the MCP server/client implementation
* `Tool`: Visual representation of the tool's functionality
* `Prompt`: Icon to display alongside prompt templates
* `Resource`: Visual indicator for different resource types

Multiple icons can be provided to support different display contexts and resolutions. Clients should select the most appropriate icon based on their UI requirements.
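
One possible selection policy is to filter by theme and then take the closest width. The specification does not prescribe this policy; `pickIcon` is a hypothetical name, and the sketch assumes an icon with no `sizes` or no `theme` fits any size or theme.

```typescript
interface Icon {
  src: string;
  mimeType?: string;
  sizes?: string[];
  theme?: "light" | "dark";
}

// Hypothetical policy: matching theme first, then the width closest to targetPx.
function pickIcon(
  icons: Icon[],
  targetPx: number,
  theme: "light" | "dark",
): Icon | undefined {
  let best: Icon | undefined;
  let bestGap = Infinity;
  for (const icon of icons) {
    // Assumption: an icon without a theme suits either background.
    if (icon.theme !== undefined && icon.theme !== theme) continue;
    // Assumption: missing sizes is treated like "any".
    for (const size of icon.sizes ?? ["any"]) {
      // parseInt reads the width from a "48x48" style string.
      const width = size === "any" ? targetPx : parseInt(size, 10);
      if (Number.isNaN(width)) continue;
      const gap = Math.abs(width - targetPx);
      if (gap < bestGap) {
        best = icon;
        bestGap = gap;
      }
    }
  }
  return best;
}
```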