# Versioning and Compatibility
Source: https://modelcontextprotocol.io/specification/2026-07-28/basic/versioning

This page defines how a client and server agree on the protocol they speak:
the protocol version, declared on every request; optional extensions,
negotiated through capabilities; and interoperability with earlier,
handshake-based protocol revisions.

There is no negotiation handshake. Every request carries its protocol
version, and the server accepts or rejects each request independently:

```mermaid
sequenceDiagram
    participant Client
    participant Server

    Client->>Server: request (with `_meta`)
    alt server supports requested version
        Server-->>Client: result
    else version unsupported
        Server-->>Client: UnsupportedProtocolVersionError
        Note over Client,Server: Client retries with a mutually supported version
    end
```

## Terminology

This page uses the following terms for interoperability across protocol
revisions:

* **Modern**: protocol versions that convey version, identity, and
  capabilities as per-request metadata (revision `2026-07-28` and later).
* **Legacy**: protocol versions that establish a session with an
  `initialize` handshake (`2025-11-25` and earlier).
* **Dual-era**: an implementation that supports both modern and legacy
  versions.
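
These definitions can be sketched as a classification over version strings.
The sketch assumes every version is an ISO `YYYY-MM-DD` date, as in the
revisions named on this page; the function names are hypothetical.

```python
from datetime import date

FIRST_MODERN = date(2026, 7, 28)
LAST_LEGACY = date(2025, 11, 25)


def version_era(version: str) -> str:
    """Hypothetical helper: classify one protocol version."""
    # Assumption: versions are ISO YYYY-MM-DD dates.
    released = date.fromisoformat(version)
    if released >= FIRST_MODERN:
        return "modern"
    if released <= LAST_LEGACY:
        return "legacy"
    # Dates between the two cutoffs are covered by neither definition.
    raise ValueError(f"no era is defined for version {version}")


def implementation_era(supported: list[str]) -> str:
    """Hypothetical helper: classify an implementation by its versions."""
    eras = {version_era(version) for version in supported}
    if not eras:
        raise ValueError("an implementation supports at least one version")
    return "dual-era" if len(eras) == 2 else eras.pop()
```

A version is either modern or legacy; only an implementation can be dual-era.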

## Protocol Version Negotiation

Every request declares the protocol version it uses in its
[`_meta`](/specification/2026-07-28/basic/index#_meta) field. On HTTP, the
version is also carried in the
[`MCP-Protocol-Version` header](/specification/2026-07-28/basic/transports/streamable-http#protocol-version-header).
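
A minimal sketch of declaring the version in both places follows. The key
`io.modelcontextprotocol/protocolVersion` and the placement of `_meta` inside
`params` are assumptions, `build_http_request` is hypothetical, and the other
required `_meta` fields and headers are omitted; the linked pages are
authoritative.

```python
import json

# Assumption: key name modeled on other io.modelcontextprotocol/* _meta keys.
PROTOCOL_VERSION_KEY = "io.modelcontextprotocol/protocolVersion"


def build_http_request(
    request_id: int, method: str, params: dict, version: str
) -> tuple[dict, str]:
    """Hypothetical helper: return (headers, body) for one request."""
    # Preserve any caller-supplied _meta entries and add the version.
    meta = {**params.get("_meta", {}), PROTOCOL_VERSION_KEY: version}
    body = {
        "jsonrpc": "2.0",
        "id": request_id,
        "method": method,
        # Assumption: _meta is nested inside params.
        "params": {**params, "_meta": meta},
    }
    headers = {
        "Content-Type": "application/json",
        "MCP-Protocol-Version": version,
    }
    return headers, json.dumps(body)
```

Deriving the header and the `_meta` entry from one argument keeps the two
values from diverging.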

If the server does not implement the requested version (whether the version
is unknown to the server, or is a known version the server has chosen not to
support), it **MUST** respond with an
[`UnsupportedProtocolVersionError`](/specification/2026-07-28/schema#unsupportedprotocolversionerror)
listing the versions it does support:

```json
{
  "jsonrpc": "2.0",
  "id": 1,
  "error": {
    "code": -32022,
    "message": "Unsupported protocol version",
    "data": {
      "supported": ["2026-07-28", "2025-11-25"],
      "requested": "1900-01-01"
    }
  }
}
```
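
The server-side check that produces this response might look like the sketch
below. The error code, message, and `data` fields come from the example above;
`check_version` is a hypothetical name, and extracting the requested version
from `_meta` is assumed to happen earlier.

```python
from typing import Optional

UNSUPPORTED_PROTOCOL_VERSION = -32022
SUPPORTED_VERSIONS = ["2026-07-28", "2025-11-25"]


def check_version(request_id: int, requested: str) -> Optional[dict]:
    """Hypothetical helper: return an error response, or None to proceed."""
    if requested in SUPPORTED_VERSIONS:
        return None
    # Unknown versions and deliberately unsupported ones get the same error.
    return {
        "jsonrpc": "2.0",
        "id": request_id,
        "error": {
            "code": UNSUPPORTED_PROTOCOL_VERSION,
            "message": "Unsupported protocol version",
            "data": {
                "supported": list(SUPPORTED_VERSIONS),
                "requested": requested,
            },
        },
    }
```

The check keeps no state between calls, so each request is accepted or
rejected independently.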

The client **SHOULD** select a mutually supported version from the `supported`
list and retry the request, or surface an error to the user if no compatible
version exists.
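
One way to express this retry is sketched below. `send` is a hypothetical
callback that issues the request at a given version and returns the decoded
JSON-RPC response; ordering `client_versions` by preference and retrying only
once are assumptions.

```python
from typing import Callable

UNSUPPORTED_PROTOCOL_VERSION = -32022


class NoCompatibleVersion(Exception):
    """Hypothetical error to surface to the user."""


def call_with_retry(
    send: Callable[[str], dict], client_versions: list[str]
) -> dict:
    # Assumption: client_versions is non-empty, most preferred first.
    response = send(client_versions[0])
    error = response.get("error")
    if error is None or error.get("code") != UNSUPPORTED_PROTOCOL_VERSION:
        return response  # A result or an unrelated error: nothing to retry.

    supported = error["data"]["supported"]
    for version in client_versions[1:]:
        if version in supported:
            return send(version)  # Retry once at the best shared version.
    raise NoCompatibleVersion(
        f"client supports {client_versions}, server supports {supported}"
    )
```

Here `client_versions` would list only versions usable per request; a legacy
version in `supported` requires the `initialize` handshake instead.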

Servers **MUST** implement
[`server/discover`](/specification/2026-07-28/server/discover). Clients
**MAY** call it before sending any other request to learn the server's
supported versions up front, but are not required to do so: a client is free to
invoke any RPC directly and handle `UnsupportedProtocolVersionError` if its
preferred version is not supported.
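
The up-front approach can be sketched as follows. Because `server/discover`
is itself a versioned request, it can also be rejected, and the error carries
the same list. The result field name `supportedVersions` is an assumption, and
`send` is a hypothetical callback taking a method and a version.

```python
from typing import Callable

UNSUPPORTED_PROTOCOL_VERSION = -32022


def learn_supported_versions(
    send: Callable[[str, str], dict], preferred: str
) -> list[str]:
    """Hypothetical helper: ask the server which versions it supports."""
    response = send("server/discover", preferred)
    if "result" in response:
        # Assumption: the DiscoverResult field is named supportedVersions.
        return response["result"]["supportedVersions"]
    error = response["error"]
    if error["code"] == UNSUPPORTED_PROTOCOL_VERSION:
        # The rejection still tells the client which versions would work.
        return error["data"]["supported"]
    raise RuntimeError(f"server/discover failed: {error['message']}")
```

Discovering first costs one extra round trip on every first contact, whereas
calling directly costs one only when the preferred version is rejected.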

## Extension Negotiation

Clients and servers can negotiate support for optional
[extensions](/extensions/overview) beyond the core protocol. Extensions
are advertised in the `extensions` field of capabilities, which is a map of
extension identifiers to per-extension settings objects. Extension identifiers
**MUST** follow the [`_meta` key naming rules](/specification/2026-07-28/basic/index#_meta),
with a mandatory prefix.
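
A rough validator illustrates the mandatory prefix. The grammar below follows
the linked naming rules (dot-separated labels, a slash, then a name that may
be empty), and `is_extension_id` is hypothetical; the linked rules take
precedence.

```python
import re

# A label starts with a letter and ends with a letter or digit,
# with letters, digits, or hyphens in between.
LABEL = r"[A-Za-z](?:[A-Za-z0-9-]*[A-Za-z0-9])?"
# Unless empty, a name starts and ends with a letter or digit, and may contain
# dots, underscores, and hyphens in between.
NAME = r"[A-Za-z0-9](?:[A-Za-z0-9._-]*[A-Za-z0-9])?"
EXTENSION_ID = re.compile(rf"{LABEL}(?:\.{LABEL})*/(?:{NAME})?")


def is_extension_id(identifier: str) -> bool:
    """Hypothetical helper: True if the identifier is prefix/name shaped."""
    return EXTENSION_ID.fullmatch(identifier) is not None
```

Under this grammar, `io.modelcontextprotocol/ui` passes and a bare `ui` fails
because it has no prefix.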

The following is an example of a client that advertises the
[MCP Apps extension](/extensions/apps/overview) identified as `io.modelcontextprotocol/ui`:

```json
{
  "_meta": {
    "io.modelcontextprotocol/clientCapabilities": {
      "extensions": {
        "io.modelcontextprotocol/ui": {
          "mimeTypes": ["text/html;profile=mcp-app"]
        }
      }
    }
  }
}
```

The following is an example of a server that advertises the
[Tasks extension](/extensions/tasks/overview) identified as `io.modelcontextprotocol/tasks`
in its `server/discover` result:

```json
{
  "capabilities": {
    "tools": {},
    "extensions": {
      "io.modelcontextprotocol/tasks": {}
    }
  }
}
```

Each extension specifies the schema of its settings object; an empty object
indicates support with no additional settings.

If one party supports an extension but the other does not, the supporting
party **MUST** either revert to core protocol behavior or reject the request
with an appropriate error. Extensions **SHOULD** document their expected
fallback behavior.
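
The supporting party's decision can be sketched as below. `select_behavior`,
`ExtensionRequired`, and `has_core_fallback` are hypothetical; whether a core
fallback exists would come from the extension's own documentation.

```python
from typing import Optional


class ExtensionRequired(Exception):
    """Hypothetical error, mapped to an appropriate JSON-RPC error."""


def select_behavior(
    extension_id: str, peer_capabilities: dict, has_core_fallback: bool
) -> tuple[str, Optional[dict]]:
    """Hypothetical helper: return (behavior, peer settings)."""
    extensions = peer_capabilities.get("extensions", {})
    # Test membership, not truthiness: {} means "supported, no settings".
    if extension_id in extensions:
        return "extension", extensions[extension_id]
    if has_core_fallback:
        return "core", None
    raise ExtensionRequired(f"peer does not support {extension_id}")
```

A truthiness check such as `if extensions.get(extension_id)` would wrongly
treat an empty settings object as a lack of support.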

## Backward Compatibility with Initialization-Based Versions

A server that wishes to support both [legacy](#terminology) clients (which
expect an `initialize` handshake) and [modern](#terminology) clients (which
use per-request metadata) **MAY** implement both behaviors.

A client that needs to interoperate with both kinds of servers detects the
server's era with transport-specific mechanics, specified in the binding
pages:

* [stdio](/specification/2026-07-28/basic/transports/stdio#backward-compatibility):
  probe with `server/discover` and fall back on any error that is not a
  recognized modern error.
* [Streamable HTTP](/specification/2026-07-28/basic/transports/streamable-http#backward-compatibility):
  attempt a modern request and inspect the body of a `400 Bad Request`
  before falling back.

In both cases, a recognized modern JSON-RPC error (such as
[`UnsupportedProtocolVersionError`](/specification/2026-07-28/schema#unsupportedprotocolversionerror))
identifies a modern server: the client retries with a supported version
rather than falling back. Any other error, or a stdio probe that times out,
identifies a legacy server.
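
The two detection paths can be sketched as pure functions over the server's
reply. The function names are hypothetical, and `MODERN_ERROR_CODES` holds
error codes that the MCP specification defines; the binding pages are
authoritative.

```python
import json
from typing import Optional

# HeaderMismatch, MissingRequiredClientCapability, and
# UnsupportedProtocolVersionError.
MODERN_ERROR_CODES = {-32020, -32021, -32022}


def is_modern_error(message: object) -> bool:
    if not isinstance(message, dict):
        return False
    error = message.get("error")
    return isinstance(error, dict) and error.get("code") in MODERN_ERROR_CODES


def era_from_stdio_probe(response: Optional[dict]) -> str:
    """Classify the reply to server/discover; None stands for a timeout."""
    if response is None:
        return "legacy"
    if "result" in response or is_modern_error(response):
        return "modern"
    return "legacy"


def era_from_http_response(status: int, body: str) -> str:
    """Classify the reply to the first modern HTTP request."""
    if 200 <= status < 300:
        return "modern"
    if 400 <= status < 500:
        try:
            message = json.loads(body)
        except json.JSONDecodeError:
            return "legacy"  # A non-JSON body cannot be a modern error.
        return "modern" if is_modern_error(message) else "legacy"
    # Anything else identifies a legacy server.
    return "legacy"
```

The status code alone is not enough on HTTP: both eras can answer with
`400 Bad Request`, so the body decides.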

The era is a property of the server, not of an individual request. Clients
**SHOULD** cache the detected era for the lifetime of the server
process (stdio) or origin (HTTP), and **MAY** persist it across restarts of
the same server configuration, re-probing if the cached assumption later
fails.
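
A minimal in-memory sketch of caching with re-probing follows. `EraCache`,
`EraMismatch`, `probe`, and `send` are hypothetical; the key stands for a
process identifier (stdio) or an origin (HTTP), and persistence is omitted.

```python
from typing import Callable


class EraMismatch(Exception):
    """Hypothetical signal that the cached era proved wrong."""


class EraCache:
    """Hypothetical cache of detected eras, one entry per server."""

    def __init__(self, probe: Callable[[str], str]) -> None:
        self._probe = probe
        self._eras: dict[str, str] = {}

    def get(self, key: str) -> str:
        # Probe only when no era is cached for this server.
        if key not in self._eras:
            self._eras[key] = self._probe(key)
        return self._eras[key]

    def call(self, key: str, send: Callable[[str], dict]) -> dict:
        try:
            return send(self.get(key))
        except EraMismatch:
            # Drop the stale entry, re-probe, and retry once.
            self._eras.pop(key, None)
            return send(self.get(key))
```

A second `EraMismatch` propagates to the caller instead of looping.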

A server that supports only [modern](#terminology) versions **SHOULD** name
the protocol versions it supports in any error it returns to an `initialize`
request, on any transport: legacy clients have no fall-forward mechanism, and
this message may be the only diagnostic they can surface to users.
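
Such an error might be built as in this sketch. On stdio, the error code is
implementation-defined; JSON-RPC's "Method not found" code (`-32601`)
and this message wording are one possible choice, and `reject_initialize` is
hypothetical.

```python
METHOD_NOT_FOUND = -32601  # One possible choice of code on stdio.


def reject_initialize(request_id: int, supported: list[str]) -> dict:
    """Hypothetical helper: answer initialize on a modern-only stdio server."""
    versions = ", ".join(supported)
    return {
        "jsonrpc": "2.0",
        "id": request_id,
        "error": {
            "code": METHOD_NOT_FOUND,
            # Name the versions in the human-readable message itself.
            "message": (
                "initialize is not supported; this server supports "
                f"protocol versions: {versions}"
            ),
        },
    }
```

Placing the versions in `message` rather than only in `data` makes them
visible even when a legacy client displays nothing but the message text.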

### Compatibility Matrix

The following matrix summarizes the expected outcome of every combination of
client and server era:

| Client | Server | Outcome |
| - | - | - |
| Modern | Modern | Works. `server/discover` is optional; version mismatches surface as `UnsupportedProtocolVersionError` and the client retries with a mutually supported version. |
| Modern | Legacy | Fails. The server may reject the request with an implementation-defined error, stay silent, or even process an era-ambiguous method under legacy semantics. On stdio, clients **SHOULD** send `server/discover` first to fail deterministically; the client then surfaces an actionable error to the user. |
| Modern | Dual-era | Works. `server/discover` is optional; version mismatches surface as `UnsupportedProtocolVersionError` and the client retries with a mutually supported version. The server serves the client statelessly according to that version. |
| Dual-era | Modern | Works. The stdio probe returns a `DiscoverResult` (or `UnsupportedProtocolVersionError`); on HTTP, the first modern request succeeds or returns a modern error. The client stays modern. |
| Dual-era | Legacy | Works. stdio: the probe returns a non-modern error or times out, and the client falls back to `initialize`. HTTP: the modern request returns a `4xx` without a recognized modern error body, and the client falls back to `initialize` (and possibly further to the deprecated HTTP+SSE transport). |
| Dual-era | Dual-era | Works. The stdio probe returns a `DiscoverResult` (or `UnsupportedProtocolVersionError`); on HTTP, the first modern request succeeds or returns a modern error. If there is a mutually supported modern version, the client stays modern. |
| Legacy | Modern | Fails. stdio: the server rejects `initialize` with a JSON-RPC error; the exact code is implementation-defined (`initialize` is an unknown method and the request also lacks the required `_meta` fields). HTTP: the request is missing the required headers and is rejected per [server validation](/specification/2026-07-28/basic/transports/streamable-http#server-validation) with `400 Bad Request` (a client on the deprecated HTTP+SSE transport fails at its opening `GET` instead). Legacy clients have no fall-forward mechanism. |
| Legacy | Dual-era | Works. The server answers `initialize` and serves the client according to the negotiated legacy revision. |
| Legacy | Legacy | Works according to the legacy revision; out of scope for this document. |
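
At the level of eras, the matrix reduces to a set intersection. The sketch
below is a simplification with hypothetical names: it ignores individual
versions, so it assumes a mutually supported version exists in the shared era.

```python
from typing import Optional

SPEAKS = {
    "modern": {"modern"},
    "legacy": {"legacy"},
    "dual-era": {"modern", "legacy"},
}


def shared_era(client: str, server: str) -> Optional[str]:
    """Hypothetical helper: the era used, or None if the pairing fails."""
    shared = SPEAKS[client] & SPEAKS[server]
    # Assumption: a shared era implies a shared version within it.
    if "modern" in shared:
        return "modern"  # Modern wins when both eras are available.
    if "legacy" in shared:
        return "legacy"
    return None
```

Only the Modern/Legacy and Legacy/Modern pairings have an empty intersection,
matching the two rows that fail.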

A dual-era **server** selects its behavior from how the client opens:

* A request carrying modern per-request `_meta` is served statelessly
  according to this revision.
* An `initialize` request selects legacy semantics, scoped to the server
  process (stdio) or the session (HTTP), as specified by the negotiated
  legacy protocol version.

A dual-era server **MAY** serve both eras concurrently on the same endpoint
or process.
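
This selection can be sketched as a small dispatcher. The key
`io.modelcontextprotocol/protocolVersion`, the nesting of `_meta` in `params`,
and rejecting requests that match neither era are assumptions;
`DualEraRouter` and `scope` (the stdio process or HTTP session) are
hypothetical.

```python
# Assumption: the presence of this key marks modern per-request metadata.
PROTOCOL_VERSION_KEY = "io.modelcontextprotocol/protocolVersion"


class DualEraRouter:
    """Hypothetical router choosing semantics for each incoming request."""

    def __init__(self) -> None:
        self._legacy_scopes: set[str] = set()

    def route(self, request: dict, scope: str) -> str:
        # Assumption: _meta is nested inside params.
        meta = request.get("params", {}).get("_meta", {})
        if PROTOCOL_VERSION_KEY in meta:
            return "modern"  # Stateless: nothing is recorded.
        if request["method"] == "initialize":
            self._legacy_scopes.add(scope)
            return "legacy"
        if scope in self._legacy_scopes:
            return "legacy"  # Follows an earlier initialize in this scope.
        return "reject"  # Assumption: neither era applies.
```

Only legacy traffic needs stored state, so modern requests can be served
alongside open legacy sessions without consulting it.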